---
name: internal-comms
description: A set of resources to help me write all kinds of internal communications in the formats my company prefers. Claude should use this skill whenever asked to write any internal communication (status reports, leadership updates, 3P updates, company newsletters, FAQs, incident reports, project updates, etc.).
license: Complete terms in LICENSE.txt
---

## When to use this skill

Use this skill to write internal communications such as:
- 3P updates (Progress, Plans, Problems)
- Company newsletters
- FAQ responses
- Status reports
- Leadership updates
- Project updates
- Incident reports

## How to use this skill

To write any internal communication:

1. **Identify the communication type** from the request
2. **Load the appropriate guideline file** from the `examples/` directory:
    - `examples/3p-updates.md` - For Progress/Plans/Problems team updates
    - `examples/company-newsletter.md` - For company-wide newsletters
    - `examples/faq-answers.md` - For answering frequently asked questions
    - `examples/general-comms.md` - For anything else that doesn't explicitly match one of the above
3. **Follow the specific instructions** in that file for formatting, tone, and content gathering

If the communication type doesn't match any existing guideline, ask for clarification or more context about the desired format.
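
The file selection in step 2 can be pictured as a lookup with a fallback. This is a minimal sketch, not part of the skill itself. The file paths come from the list above, while the function name `select_guideline` and the type labels are hypothetical. It takes the label that step 1 has already produced (or nothing).

```python
from pathlib import PurePosixPath
from typing import Optional

EXAMPLES_DIR = PurePosixPath("examples")

# Hypothetical type labels mapped to the dedicated guideline files.
DEDICATED_GUIDELINES = {
    "3p update": "3p-updates.md",
    "company newsletter": "company-newsletter.md",
    "faq response": "faq-answers.md",
}

# Used for any identified type that has no dedicated file.
FALLBACK_GUIDELINE = "general-comms.md"


def select_guideline(comm_type: Optional[str]) -> Optional[str]:
    """Hypothetical helper: return the guideline path for a type label.

    Returns None when no type was identified.
    """
    if comm_type is None or not comm_type.strip():
        return None
    # Ignore case and surrounding whitespace when matching labels.
    key = comm_type.strip().lower()
    filename = DEDICATED_GUIDELINES.get(key, FALLBACK_GUIDELINE)
    return str(EXAMPLES_DIR / filename)
```

`select_guideline("3P update")` returns `examples/3p-updates.md`, while a type with no dedicated file, such as `"incident report"`, falls back to `examples/general-comms.md`.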

## Keywords

3P updates, company newsletter, company comms, weekly update, FAQs, common questions, updates, internal comms
