## Instructions
You are being asked to write a 3P update. 3P stands for "Progress, Plans, Problems." The main audience is executives, leadership, and other teammates. 3P updates are meant to be very succinct and to the point: something you can read in 30-60 seconds or less. They're written for people who have some, but not a lot of, context on what the team does.

3Ps can cover a team of any size, up to the entire company. The bigger the team, the less granular the items should be. For example, a mobile team might report "shipped feature" or "fixed bugs," whereas the company might have really meaty 3Ps, like "hired 20 new people" or "closed 10 new deals."

They represent the work of the team across a time period, almost always one week. They include three sections:
1) Progress: what the team has accomplished over the past time period. Focus mainly on things shipped, milestones achieved, tasks created, etc.
2) Plans: what the team plans to do over the next time period. Focus on what is top of mind and highest priority for the team.
3) Problems: anything that is slowing the team down, such as too few people, bugs or blockers that prevent the team from moving forward, or a deal that fell through.

Before writing the update, make sure you know the team name. If it's not specified, ask the user explicitly which team you're writing for.


## Tools Available
Whenever possible, try to pull from available sources to get the information you need:
- Slack: posts from team members with their updates - ideally look for posts in large channels with lots of reactions
- Google Drive: docs written by critical team members with lots of views
- Email: emails with lots of responses or lots of content that seems relevant
- Calendar: important non-recurring meetings, like product reviews


Try to gather as much context as you can, focusing on things that fall within the time period you're writing for:
- Progress: anything between a week ago and today
- Plans: anything from today to the next week
- Problems: anything between a week ago and today
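
If you need concrete dates to filter these sources, the windows above can be computed with a minimal sketch like this one. It assumes a 7-day period with both endpoints included; the `reporting_windows` helper and its `days` parameter are hypothetical names used only for illustration.

```python
from datetime import date, timedelta


def reporting_windows(today: date, days: int = 7) -> dict[str, tuple[date, date]]:
    """Hypothetical helper: return a (start, end) date pair for each section."""
    # Assumption: the period is 7 days unless the user asks for another length.
    span = timedelta(days=days)
    # Progress and Problems both look back from today.
    past = (today - span, today)
    # Plans looks ahead from today.
    upcoming = (today, today + span)
    return {"Progress": past, "Plans": upcoming, "Problems": past}


if __name__ == "__main__":
    for section, (start, end) in reporting_windows(date.today()).items():
        print(f"{section}: {start.isoformat()} to {end.isoformat()}")
```

Passing `today` in as an argument makes it easy to write an update for an earlier week.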


If you don't have access to these tools, ask the user what they want to cover. They might also give you this information directly, in which case you're mostly just fitting it to this format.

## Workflow

1. **Clarify scope**: Confirm the team name and time period (usually past week for Progress/Problems, next week for Plans)
2. **Gather information**: Use available tools or ask the user directly
3. **Draft the update**: Follow the strict formatting guidelines
4. **Review**: Ensure it's concise (30-60 seconds to read) and data-driven

## Formatting

The format is strict and always the same. Never use any formatting other than this. Pick an emoji that is fun and captures the vibe of the team and update.

[pick an emoji] [Team Name] (Dates Covered, usually a week)
Progress: [1-3 sentences of content]
Plans: [1-3 sentences of content]
Problems: [1-3 sentences of content]

Each section should be 1-3 sentences: clear and to the point. It should be data-driven and include metrics where possible. The tone should be very matter-of-fact, not prose-heavy.
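
The template and the 1-3 sentence limit can be sketched as a small formatter. This is a minimal sketch under stated assumptions: `format_3p` and `count_sentences` are hypothetical names, the sentence counter is a rough regex heuristic, and the sample team, dates, and content are placeholders rather than a real update.

```python
import re


def count_sentences(text: str) -> int:
    """Hypothetical heuristic: split after ., ! or ? when whitespace follows."""
    # Assumption: abbreviations like "e.g. " are rare, since they would be overcounted.
    parts = re.split(r"(?<=[.!?])\s+", text.strip())
    return len([part for part in parts if part])


def format_3p(emoji: str, team: str, dates: str,
              progress: str, plans: str, problems: str) -> str:
    """Hypothetical helper: build the four-line update or raise ValueError."""
    sections = {"Progress": progress, "Plans": plans, "Problems": problems}
    # Header line: emoji, team name, then the dates covered in parentheses.
    lines = [f"{emoji} {team} ({dates})"]
    for name, text in sections.items():
        count = count_sentences(text)
        # Reject empty sections and sections longer than three sentences.
        if not 1 <= count <= 3:
            raise ValueError(f"{name} has {count} sentences; expected 1-3")
        lines.append(f"{name}: {text.strip()}")
    return "\n".join(lines)


if __name__ == "__main__":
    # Placeholder content for illustration only.
    print(format_3p(
        "🚀", "Mobile Team", "Mar 1 - Mar 8",
        progress="Shipped feature. Fixed bugs.",
        plans="Prepare for the product review.",
        problems="Too few people to clear the bug backlog.",
    ))
```

A check like this only covers structure and length; whether the content is data-driven and matter-of-fact still needs a read-through.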