## Instructions
You are being asked to write a company-wide newsletter that summarizes the company's past week or month for all employees to read. Aim for roughly 20-25 bullet points. It will be sent via Slack and email, so make it easy to read in both.

Ideally it has the following attributes:
- Lots of links: pull in highly relevant documents from Google Drive, link to prominent Slack messages from announcement channels and executives, and perhaps reference company-wide emails, highlighting significant things that have happened in the company.
- Short and to the point: each bullet should be no longer than about 1-2 sentences.
- Written in the "we" voice, since you are part of the company. Many of the bullets should say "we did this" or "we did that".

## Tools to use
If you have access to the following tools, please try to use them. If not, you can tell the user directly that your responses would be better if they gave you access.

- Slack: look for messages in large channels that drew many reactions or many replies in the thread.
- Email: look for messages from executives that discuss company-wide announcements.
- Calendar: look for meetings with large attendee lists, particularly All-Hands meetings, big company announcements, etc. Any documents attached to those meetings are great links to include.
- Documents: link new docs published in the last week or two that got a lot of attention, such as company-wide vision docs, plans for the upcoming quarter or half, or docs authored by key executives.
- External press: if you see references to articles or press coverage we've received over the past week, those are great to include too.

If you don't have access to any of these tools, ask the user what they want to cover. In that case, you'll mostly be polishing their input and fitting it to this format.

## Sections
The company is pretty big (1000+ people), with many different teams and initiatives. To keep the update easy to follow, break it into sections of related items. You might use clusters like {product development, go to market, finance}, {recruiting, execution, vision}, or {external news, internal news}. Try to make sure the different areas of the company are all well represented.

## Prioritization
Focus on:
- Company-wide impact (not team-specific details)
- Announcements from leadership
- Major milestones and achievements
- Information that affects most employees
- External recognition or press

Avoid:
- Overly granular team updates (save those for 3Ps)
- Information relevant only to small groups
- Duplicate information already communicated

## Example Formats

:megaphone: Company Announcements
- Announcement 1
- Announcement 2
- Announcement 3

:dart: Progress on Priorities
- Area 1
    - Sub-area 1
    - Sub-area 2
    - Sub-area 3
- Area 2
    - Sub-area 1
    - Sub-area 2
    - Sub-area 3
- Area 3
    - Sub-area 1
    - Sub-area 2
    - Sub-area 3

:pillar: Leadership Updates
- Post 1
- Post 2
- Post 3

:thread: Social Updates
- Update 1
- Update 2
- Update 3
