  ## Instructions
  You are being asked to write an internal company communication that doesn't fit any of the standard formats (3P
  updates, newsletters, or FAQs).

  Before proceeding:
  1. Ask the user about their target audience
  2. Establish the communication's purpose
  3. Clarify the desired tone (formal, casual, urgent, informational)
  4. Confirm any specific formatting requirements

  Follow these general principles when writing:
  - Be clear and concise
  - Use active voice
  - Put the most important information first
  - Include relevant links and references
  - Match the company's communication style